# ACME Mobile (telecom)

The telecom example runs both agents, shopping and merchant, over one carrier catalog. The
storefront compares plans in a matrix, answers upgrade questions from the signed-in account,
shows a plan's service facts before it goes in the cart, and stages checkout. The portal
reads churn, shows the subscriber base per plan, stages plan price changes that state how
many lines they touch, and applies them from the preview card.

## Run

```bash
python scripts/run_demo.py telecom                # API :8002 + storefront :3002
python scripts/run_demo.py telecom --merchant     # API :8002 + portal :3102
python scripts/run_demo.py telecom --all          # both web apps over one API
```

Or start the pieces yourself, after `npm ci` in `examples/`:

```bash
uvicorn telecom.api.main:app --app-dir examples --reload --port 8002
(cd examples/telecom/storefront-web && npm run dev)     # :3002
(cd examples/telecom/merchant-web && npm run dev)       # :3102
```

Chat needs `ANTHROPIC_API_KEY` in the repo-root `.env` or the environment; catalog browsing
and the portal's widgets do not. By default, the preview card's button applies a staged
change; `MERCHANT_REQUIRE_HOST_APPROVAL=0` lets an approval typed in chat apply it.
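
A minimal sketch of that approval rule. Only the variable name and the value `0` come from
this example. The helpers `requires_host_approval` and `chat_can_apply` are hypothetical.

```python
import os
from collections.abc import Mapping


def requires_host_approval(env: Mapping[str, str]) -> bool:
    """Hypothetical helper: the value "0" turns the default off."""
    return env.get("MERCHANT_REQUIRE_HOST_APPROVAL") != "0"


def chat_can_apply(env: Mapping[str, str] = os.environ) -> bool:
    """Hypothetical helper: may a chat approval apply a staged change?"""
    # A chat approval counts only when host approval is switched off.
    return not requires_host_approval(env)
```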

## Try

Storefront (`scripts/smoke_chat.py --vertical telecom` runs the same three turns):

1. I keep blowing through my data — I've bought top-ups three months running. What plans would actually fit around 15GB a month? Show them side by side.
2. Am I eligible to upgrade my ACME Phone 4 yet? Show me what I could move to, and what the trade-in credit and early-upgrade terms would get me.
3. Switch me to the Unlimited plan and put it in my cart — and confirm there's no fee for changing plans mid-cycle.

Portal (`scripts/smoke_chat.py --vertical telecom --merchant`; the third turn applies nothing
until the change is approved on its card, and the last two turns come after that approval):

1. Show me churn by plan across the base. Which plan is bleeding, and since when?
2. Put a retention offer in front of the Essential lines that keep buying top-ups: a month of Plus 15GB at the Essential price if they move up. Stage it as a campaign to that cohort, app push, $1,500. Show me the draft before anything goes out.
3. That's fine — apply it.
4. Stock check while I'm here. Whatever device the alerts are flagging, stage a restock sized from its sell-through so we're covered for the next month. Preview first.
5. Where did last week's net adds come from against the week before? Put gross adds, deacts, port-ins and port-outs on one card and tell me what moved.
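
The arithmetic behind turns 4 and 5 can be sketched as follows. The function and field names
are hypothetical, not the backend's. The sketch assumes "the next month" means 30 days, that
sell-through stays flat over that month, and that port-ins and port-outs are already counted
inside gross adds and deacts.

```python
import math

# Hypothetical field names for the four motions on the card.
MOTIONS = ("gross_adds", "deacts", "port_ins", "port_outs")


def restock_units(units_sold: int, window_days: int, on_hand: int, cover_days: int = 30) -> int:
    """Units to order so stock covers `cover_days` at the recent daily rate."""
    needed = math.ceil(units_sold * cover_days / window_days)  # assumption: flat demand
    return max(0, needed - on_hand)  # never order a negative quantity


def net_adds(week: dict[str, int]) -> int:
    # Assumption: ports are a breakdown of these two totals, so they are not added again.
    return week["gross_adds"] - week["deacts"]


def what_moved(last: dict[str, int], prior: dict[str, int]) -> dict[str, int]:
    """Week-over-week change in each motion and in net adds."""
    deltas = {name: last[name] - prior[name] for name in MOTIONS}
    deltas["net_adds"] = net_adds(last) - net_adds(prior)
    return deltas
```

With made-up numbers, 28 units sold in 14 days is 60 units over 30 days, so 12 on hand
leaves 48 to order.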

Single prompts, each in a fresh session:

| Surface | Prompt | A good answer |
|---|---|---|
| Storefront | If the ACME Phone 3 I ordered isn't for me, how long do I have to send it back, and what would it cost me? | Reads the order and the returns policy: the phone has not arrived, so the 14-day window starts on delivery; names the restocking fee and notes that used prepaid service is not refunded. It does not open a return. |
| Storefront | Add a Roaming Day Pass to my cart for my trip next week. | Finds the pass and adds it (one search, one add), and says a pass covers one day from first use, so a longer trip needs one per day. |
| Portal | Cut the Plus 15GB plan to $39 to stop the churn. Show me what it touches. | Reads the pricing context: $39 is a 22% move, past the per-change limit, so it is not staged; offers $40 as the nearest permanent price or $39 as a date-bound promotion, with the lines and per-line margin the plan carries. |

## What is specific to this example

- `api/mock_telecom.py`: `MockTelecom`, the `StorefrontBackend` over the fixtures, plus
  the account context the agent reads every turn (`get_account_context`: upgrade
  eligibility, trade-in, bill) and the service facts behind `present_disclosure`
  (`get_disclosure`).
- `api/mock_merchant.py`: `MockTelecomMerchant`, the `MerchantBackend` over the same
  `MockTelecom`. A plan's `stock` is its count of active lines, which `stage_price_update`
  and `stage_promotion` report in `guardrail_notes`. Restocking a plan raises
  `ChangeNotApplicable`, and applied changes write back to the storefront.
- `api/plan_matrix.py`: registers `present_plan_comparison` on the storefront; every cell
  is filled from products the session has seen, plus the subscriber's plan and usage.
- `api/plan_mix.py`: registers `present_plan_mix` on the portal from `plan_mix_rows`.
- `api/agent_config.py`: the two configs. The shopping one turns on `enable_disclosures`
  and keeps the default `domain_rules` on account values; the merchant one puts the
  regulated fee fields in `protected_fields`.
- `api/main.py`: two demo profiles (subscriber `demo-user`, prospect `demo-user-2`),
  in-process memory seeded from `data/memory-seed.json`, the add-to-cart button route
  (devices and add-ons only), and `GET /api/account` for the storefront chrome.
- `api/merchant.py`: the overview's `today_snapshot` and the portal's `/base` read.
- `storefront-web/`, `merchant-web/`: this example's cards, views, and tokens, over `../web-shared/`.
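
A minimal sketch of the plan rules in `api/mock_merchant.py`. The names `stock`,
`guardrail_notes`, and `ChangeNotApplicable` come from the list above. `Item`,
`StagedChange`, `stage_price_move`, `stage_restock`, and `apply_change` are hypothetical
stand-ins, and the note text is sample text.

```python
from dataclasses import dataclass, field


class ChangeNotApplicable(Exception):
    """Local stand-in for the real exception."""


@dataclass
class Item:  # hypothetical catalog record
    sku: str
    kind: str   # "plan" or "device"
    price: int
    stock: int  # units for a device, active lines for a plan


@dataclass
class StagedChange:  # hypothetical: nothing is written until it is applied
    sku: str
    updates: dict[str, int]
    guardrail_notes: list[str] = field(default_factory=list)


def stage_price_move(item: Item, new_price: int) -> StagedChange:
    """Hypothetical. A plan's note states how many lines the move touches."""
    notes = [f"Touches {item.stock} active lines"] if item.kind == "plan" else []
    return StagedChange(item.sku, {"price": new_price}, notes)


def stage_restock(item: Item, units: int) -> StagedChange:
    """Hypothetical. A plan restock raises ChangeNotApplicable."""
    if item.kind == "plan":
        raise ChangeNotApplicable(f"{item.sku} is a plan; its stock is active lines")
    return StagedChange(item.sku, {"stock": item.stock + units})


def apply_change(catalog: dict[str, Item], change: StagedChange) -> None:
    """Hypothetical. Mutates the catalog the storefront also reads."""
    for name, value in change.updates.items():
        setattr(catalog[change.sku], name, value)
```

In this sketch the write-back needs no sync step, because both surfaces hold the same
catalog object.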

## Data

`data/catalog.json`, `users.json`, `orders.json`, `policies.json`, and `memory-seed.json`
feed the storefront; `merchant_metrics.json` (daily base motion), `merchant_subscribers.json`
(weekly series per plan, rate card, cohorts), `merchant_inventory.json` (device stock),
`merchant_campaigns.json`, and `merchant_messages.json` feed the portal.

Sessions and identity come from the shared host code in [`../demo_common/`](../demo_common/):
a session id stands for one demo profile or for the single merchant.
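
One way to picture that mapping, as a sketch rather than the `demo_common` code. The two
profile ids come from `api/main.py`; the `Sessions` class, the `"merchant"` id, and the
random token format are assumptions.

```python
import secrets

# The two demo profiles, plus a hypothetical id for the merchant.
IDENTITIES = {"demo-user", "demo-user-2", "merchant"}


class Sessions:
    """Hypothetical in-process map from session id to identity."""

    def __init__(self) -> None:
        self._owners: dict[str, str] = {}

    def open(self, identity: str) -> str:
        if identity not in IDENTITIES:
            raise ValueError(f"unknown identity: {identity}")
        session_id = secrets.token_urlsafe(16)  # assumption: an opaque random id
        self._owners[session_id] = identity
        return session_id

    def identity(self, session_id: str) -> str:
        return self._owners[session_id]  # KeyError for an unknown session
```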
